# Connectors

## How tool references work

Plugin files use `~~category` as a placeholder for whichever tool the user has connected in that category. For example, `~~marketing automation` might mean HubSpot, Marketo, or any other marketing automation platform with an MCP server.

Plugins are **tool-agnostic**: they describe workflows in terms of categories (design, SEO, email marketing, etc.) rather than specific products. The `.mcp.json` file pre-configures specific MCP servers, but any MCP server in the same category works in their place.
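
Switching tools is therefore a configuration change, not a workflow change. Here is a minimal sketch, assuming `.mcp.json` lists servers under a top-level `mcpServers` key with `type` and `url` fields. The server names, the `example.com` URLs, and the `swap_server` helper are hypothetical, so check your own file and each vendor's documentation for the real values.

```python
import json

# Assumption: this layout stands in for `.mcp.json`; the URLs are hypothetical.
config = json.loads("""
{
  "mcpServers": {
    "slack": {"type": "http", "url": "https://slack.example.com/mcp"},
    "hubspot": {"type": "http", "url": "https://hubspot.example.com/mcp"}
  }
}
""")


def swap_server(config, old_name, new_name, new_entry):
    """Hypothetical helper: return a copy of config with one server replaced."""
    # Keep every server except the one being replaced.
    servers = {
        name: entry
        for name, entry in config["mcpServers"].items()
        if name != old_name
    }
    servers[new_name] = new_entry
    # Preserve any other top-level keys; the input config is not modified.
    return {**config, "mcpServers": servers}


# Replace HubSpot with another marketing automation server.
updated = swap_server(
    config,
    "hubspot",
    "marketo",
    {"type": "http", "url": "https://marketo.example.com/mcp"},
)
print(sorted(updated["mcpServers"]))
# ['marketo', 'slack']
```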

## Connectors for this plugin

| Category | Placeholder | Included servers | Other options |
|----------|-------------|-----------------|---------------|
| Chat | `~~chat` | Slack | Microsoft Teams |
| Design | `~~design` | Canva, Figma | Adobe Creative Cloud |
| Marketing automation | `~~marketing automation` | HubSpot | Marketo, Pardot, Mailchimp |
| Product analytics | `~~product analytics` | Amplitude | Mixpanel, Google Analytics |
| Knowledge base | `~~knowledge base` | Notion | Confluence, Guru |
| SEO | `~~SEO` | Ahrefs, Similarweb | Semrush, Moz |
| Email marketing | `~~email marketing` | Klaviyo | Mailchimp, Brevo, Customer.io |
| Marketing analytics | `~~marketing analytics` | Supermetrics | Google Analytics, Mailchimp, Semrush |
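
Some tools in the table appear under more than one category, so a single connection can cover several placeholders. The sketch below merges the included and alternative tools for each placeholder and checks coverage. It assumes a listed tool fully covers its category, and the `categories_for` and `uncovered` helpers are hypothetical.

```python
# Included servers and other options from the table, keyed by placeholder.
TOOLS_BY_PLACEHOLDER = {
    "~~chat": {"Slack", "Microsoft Teams"},
    "~~design": {"Canva", "Figma", "Adobe Creative Cloud"},
    "~~marketing automation": {"HubSpot", "Marketo", "Pardot", "Mailchimp"},
    "~~product analytics": {"Amplitude", "Mixpanel", "Google Analytics"},
    "~~knowledge base": {"Notion", "Confluence", "Guru"},
    "~~SEO": {"Ahrefs", "Similarweb", "Semrush", "Moz"},
    "~~email marketing": {"Klaviyo", "Mailchimp", "Brevo", "Customer.io"},
    "~~marketing analytics": {
        "Supermetrics", "Google Analytics", "Mailchimp", "Semrush",
    },
}


def categories_for(tool):
    """Hypothetical helper: placeholders that list this tool, in table order."""
    return [p for p, tools in TOOLS_BY_PLACEHOLDER.items() if tool in tools]


def uncovered(connected):
    """Hypothetical helper: placeholders with none of the connected tools."""
    # Assumption: any one listed tool is enough to cover its category.
    return [
        p for p, tools in TOOLS_BY_PLACEHOLDER.items()
        if tools.isdisjoint(connected)
    ]


print(categories_for("Mailchimp"))
# ['~~marketing automation', '~~email marketing', '~~marketing analytics']
print(uncovered({"Slack", "Figma", "Mailchimp"}))
# ['~~product analytics', '~~knowledge base', '~~SEO']
```

The table is not exhaustive, so a placeholder reported as uncovered may still be served by an unlisted MCP server in that category.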
