# Marketing Plugin

A marketing plugin designed primarily for [Cowork](https://claude.com/product/cowork), Anthropic's agentic desktop application, that also works in Claude Code. It covers content creation, campaign planning, brand voice management, competitive analysis, and performance reporting.

## Installation

```bash
claude plugin marketplace add anthropics/knowledge-work-plugins
claude plugin install marketing@knowledge-work-plugins
```

## Commands

| Command | Description |
|---|---|
| `/draft-content` | Draft blog posts, social media posts, email newsletters, landing pages, press releases, and case studies |
| `/campaign-plan` | Generate a full campaign brief with objectives, channels, content calendar, and success metrics |
| `/brand-review` | Review content against your brand voice, style guide, and messaging pillars |
| `/competitive-brief` | Research competitors and generate a positioning and messaging comparison |
| `/performance-report` | Build a marketing performance report with key metrics, trends, and optimization recommendations |
| `/seo-audit` | Run a comprehensive SEO audit covering keyword research, on-page analysis, content gaps, technical checks, and competitor comparison |
| `/email-sequence` | Design and draft multi-email sequences such as nurture flows, onboarding series, and drip campaigns |

## Skills

| Skill | Description |
|---|---|
| `content-creation` | Content type templates, writing best practices by channel, SEO fundamentals, headline formulas, and CTA guidance |
| `campaign-planning` | Campaign frameworks, channel selection, content calendar creation, budget allocation, and success metrics |
| `brand-voice` | Brand voice documentation, voice attributes, tone adaptation, style guide enforcement, and terminology management |
| `competitive-analysis` | Competitive research methodology, messaging comparison, content gap analysis, positioning, and battlecard creation |
| `performance-analytics` | Key metrics by channel, reporting templates, trend analysis, attribution modeling, and optimization frameworks |

## Example Workflows

### Drafting a Blog Post

```
> /draft-content
Type: blog post
Topic: How AI is transforming B2B marketing
Audience: Marketing directors at mid-market SaaS companies
Key messages: AI saves time on repetitive tasks, improves personalization, requires human oversight
Tone: Authoritative but approachable
Length: 1200 words
```

Claude will generate a structured blog post draft with an engaging headline, an introduction that opens with a hook, organized sections, SEO-optimized subheadings, and a clear call to action.

### Planning a Campaign

```
> /campaign-plan
Goal: Drive 500 signups for our new product launch
Audience: Technical decision-makers at enterprise companies
Timeline: 6 weeks
Budget range: $20,000-$30,000
```

Claude will produce a campaign brief covering objectives, audience segmentation, key messages, channel strategy, a week-by-week content calendar, and KPIs to track.
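To sanity-check those KPIs, you can work out what the example inputs imply on their own. This is a minimal sketch, assuming the entire budget counts toward signups and that signups arrive evenly across the six weeks. The variable names are illustrative and are not part of the plugin.

```bash
# Inputs copied from the /campaign-plan example (variable names are hypothetical)
goal=500          # target signups
weeks=6           # campaign timeline
budget_min=20000  # low end of the budget range, in dollars
budget_max=30000  # high end of the budget range, in dollars

# Assumption: the whole budget is attributed to signups
cost_min=$((budget_min / goal))
cost_max=$((budget_max / goal))

# Assumption: even pacing; round up so the weekly targets add up to at least the goal
weekly_target=$(((goal + weeks - 1) / weeks))

printf 'Cost per signup: $%d-$%d\n' "$cost_min" "$cost_max"  # Cost per signup: $40-$60
printf 'Signups per week: %d\n' "$weekly_target"             # Signups per week: 84
```

A real launch is unlikely to pace evenly, so treat these figures as a baseline to compare the brief against.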

### Reviewing Content Against Brand Guidelines

```
> /brand-review
[paste your draft content]
```

If your brand style guide is configured in local settings, Claude will check your content against its voice, tone, terminology, and messaging pillars. Otherwise, Claude will ask about your guidelines or provide a generic review for clarity, consistency, and professionalism.

## Configuration

For personalized output, define your brand voice, style guide, and target personas in a local settings file. Commands like `/draft-content` and `/brand-review` then apply your brand standards automatically instead of asking for them each time.

## MCP Integrations

> If you see unfamiliar placeholders or need to check which tools are connected, see [CONNECTORS.md](CONNECTORS.md).

This plugin works with the following MCP servers:

- **Slack**: Share drafts, reports, and briefs with your team
- **Canva**: Create and edit design assets
- **Figma**: Access design files and brand assets
- **HubSpot**: Pull campaign data, manage contacts, and track marketing automation
- **Amplitude**: Pull product analytics and user behavior data for performance reporting
- **Notion**: Access briefs, style guides, and campaign documents
- **Ahrefs**: Run SEO keyword research, backlink analysis, and site audits
- **Similarweb**: Analyze competitor traffic and benchmark against the market
- **Klaviyo**: Draft and review email marketing sequences and campaigns
- **Supermetrics**: Pull marketing data from multiple platforms for analytics and reporting
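In Claude Code, one rough way to see which of these servers are absent from your setup is to compare the list above against the output of `claude mcp list`. This is a minimal sketch: `missing_servers` is a hypothetical helper, and it assumes each configured server's entry contains the product name.

```bash
# Hypothetical helper: reads a server listing on stdin and prints
# each integration from this README that the listing does not mention.
missing_servers() {
  listing=$(cat)
  for name in slack canva figma hubspot amplitude notion \
              ahrefs similarweb klaviyo supermetrics; do
    # Assumption: a configured server's entry contains the product name (case-insensitive)
    printf '%s\n' "$listing" | grep -qi "$name" || echo "$name"
  done
}
```

Run it as `claude mcp list | missing_servers`. A server that is not printed was found in the listing, which does not by itself confirm that it is authenticated or connected.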
